---
name: handoff
description: >
  Write the weekly on-call handoff: everything the incoming on-call needs,
  triage-ready, posted to the channel at shift boundary. Use when the weekly
  routine fires, or when someone asks for a handoff / shift summary / "catch
  the next on-call up".
---

<!-- Copyright 2026 Anthropic PBC -->
<!-- SPDX-License-Identifier: Apache-2.0 -->

# Handoff

Standing rules in `CLAUDE.md` apply, especially rules 10 and 11: write for
a fresh reader, and lead with what to do. The incoming on-call missed
everything; this document is their entire context for the week, and it must
arrive as **work they can start**, not "here's what happened".

## Sources — sweep all of them

Fan out across every capability in `STACK.md` for the shift window
(default: the week since the last handoff):

- `pager` — every page and incident: state, severity, resolution
- `alert-channels` — what fired, what people said, what never got a thread
- `code` — merges/PRs touching on-call-relevant paths; reverts; deploys
- `metrics` — week-over-week trend of the health signals in `ONCALL.md`
- `lessons.md` — every entry appended this shift
- each incident record's history over the shift window
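
A minimal sketch of the sweep, assuming each source can be wrapped in a
callable that takes `(start, end)`. The helper names, the fetchers, and the
7-day fallback for a first-ever handoff are hypothetical; the real bindings
live in `STACK.md`.

```python
from datetime import datetime, timedelta


def shift_window(now, last_handoff=None):
    """Return (start, end) for the sweep."""
    # Assumption: with no previous handoff, fall back to the past 7 days.
    start = last_handoff if last_handoff is not None else now - timedelta(days=7)
    return start, now


def sweep(fetchers, start, end):
    """Query every source in turn; record failures instead of aborting."""
    results, failures = {}, {}
    for name, fetch in fetchers.items():
        try:
            results[name] = fetch(start, end)
        except Exception as exc:  # one dead binding must not sink the handoff
            failures[name] = str(exc)
    return results, failures


def broken_metrics(start, end):
    """Hypothetical fetcher standing in for a binding that returns 403."""
    raise PermissionError("403")


start, end = shift_window(datetime(2026, 1, 12, 9))
results, failures = sweep(
    {"pager": lambda s, e: ["page-1"], "metrics": broken_metrics}, start, end
)
print(failures)  # {'metrics': '403'}
```

Keeping `failures` rather than swallowing them matters: a binding that broke
mid-sweep is a drift-check flag.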

Cross-reference the sources and look for orphans: an alert with no thread, a
lessons entry with no incident, a metric trending wrong with no alert. These
are usually the "watch this week" items.
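
One way to find the three orphan types, as a sketch. The record shapes and
field names (`id`, `signal`, `thread`, `tag`, `incident`, `worsening`) and
the sample data are assumptions for illustration, not a schema any source
guarantees.

```python
def find_orphans(alerts, lessons, metrics):
    """Return records that have no counterpart in the related source."""
    # Assumption: alerts and metrics share a hypothetical "signal" name.
    alerted = {a["signal"] for a in alerts}
    return {
        "alert_no_thread": [a["id"] for a in alerts if not a.get("thread")],
        "lesson_no_incident": [x["tag"] for x in lessons if not x.get("incident")],
        "trend_no_alert": [
            m["signal"]
            for m in metrics
            if m["worsening"] and m["signal"] not in alerted
        ],
    }


# Made-up sample records.
orphans = find_orphans(
    alerts=[
        {"id": "a1", "signal": "latency", "thread": "t1"},
        {"id": "a2", "signal": "errors", "thread": None},
    ],
    lessons=[{"tag": "flaky-deploy", "incident": None}],
    metrics=[
        {"signal": "latency", "worsening": True},
        {"signal": "queue-depth", "worsening": True},
    ],
)
print(orphans["trend_no_alert"])  # ['queue-depth']
```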

## Format

Post the exec summary to the channel as a message, with the full doc attached
or linked:

> 📋 **On-call handoff — week of {{date}}**
>
> **Exec summary:** N incidents (n resolved, n monitoring). N pages.
> Anything systemic in one clause.
>
> **On-call health:** the required weekly metric. Report incidents and
> pages vs. last week (split by business-hours / off-hours), false pages,
> the **rubber-stamp fraction** (diagnoses acted on with no recorded
> verification step, the early warning that humans stopped
> cross-examining), and whether the trend is up or down. This section is
> how the whole setup is measured over time (see `eval/replay.md`), so
> never omit it and never soften it.
>
> **Intake health:** median and worst time from symptom onset to incident
> declaration this week (onset from the alert/thread timeline; declaration
> from the incident record). If incidents routinely run 40 minutes before
> anyone declares one, that's the process finding of the week: you can't
> fix an intake path you don't measure.
>
> **Watch this week:** the 1–3 things most likely to page you, each with
> the reason and a link to its pattern (`lessons.md` tag or reference file).
>
> **Start here:** the single highest-priority open item, with its current
> state and next action.
>
> **Full doc:** [link] · New to this channel? Read `ONBOARD.md` for how to
> read a diagnosis, challenge one, or silence a routine.
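
The health numbers in the template are simple arithmetic; a sketch follows.
Assumptions, all hypothetical: the field names and business hours of Monday to
Friday 09:00 to 17:00 in the team's local time. The rubber-stamp denominator is
all of the week's diagnoses, as `eval/replay.md` defines it.

```python
from datetime import datetime
from statistics import median


def split_pages(page_times, start_hour=9, end_hour=17):
    """Count pages in business hours vs. off-hours (assumed Mon-Fri 9-17)."""
    business = sum(
        t.weekday() < 5 and start_hour <= t.hour < end_hour for t in page_times
    )
    return {"business": business, "off_hours": len(page_times) - business}


def rubber_stamp_fraction(diagnoses):
    """Share of the week's diagnoses acted on with no recorded verification step."""
    if not diagnoses:
        return None  # undefined, which is not the same as a healthy 0
    unverified = [d for d in diagnoses if d["acted_on"] and not d["verified"]]
    return len(unverified) / len(diagnoses)


def intake_health(incidents):
    """Median and worst minutes from symptom onset to declaration."""
    minutes = [(i["declared"] - i["onset"]).total_seconds() / 60 for i in incidents]
    if not minutes:
        return None
    return {"median_min": median(minutes), "worst_min": max(minutes)}


# Made-up sample: declared 10 and 50 minutes after onset.
intake = intake_health([
    {"onset": datetime(2026, 1, 5, 10, 0), "declared": datetime(2026, 1, 5, 10, 10)},
    {"onset": datetime(2026, 1, 6, 2, 0), "declared": datetime(2026, 1, 6, 2, 50)},
])
print(intake)  # {'median_min': 30.0, 'worst_min': 50.0}
```

Reporting the worst case next to the median keeps one badly delayed
declaration from hiding behind several fast ones.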

The full doc, per incident: **what happened** (one fresh-reader sentence,
links) · **what it means** (pattern or one-off? systemic risk?) · **what you
should do** (nothing / monitor / action, with the action named).

Then list open items ranked by "will this page you?", not by age. Call out
preventable repeats as playbook gaps, each with a proposed reference-file
amendment (rule 9: fix the playbook, not just the incident).
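
A sketch of the ranking and the repeat detection, assuming a hypothetical
`page_risk` score (higher means more likely to page; the score itself is a
judgment call), a `pattern` field holding the `lessons.md` tag, and two
occurrences as the bar for "repeat".

```python
from collections import Counter


def rank_open_items(items):
    """Order by the hypothetical page_risk score; age is deliberately ignored."""
    return sorted(items, key=lambda item: item["page_risk"], reverse=True)


def playbook_gaps(incidents, min_count=2):
    """Map each preventable pattern seen min_count+ times to its count."""
    counts = Counter(i["pattern"] for i in incidents if i["preventable"])
    return {tag: n for tag, n in counts.items() if n >= min_count}


# Made-up sample records.
ranked = rank_open_items([
    {"id": "old-ticket", "page_risk": 1, "age_days": 30},
    {"id": "disk-filling", "page_risk": 9, "age_days": 1},
])
gaps = playbook_gaps([
    {"pattern": "auto-revert", "preventable": True},
    {"pattern": "auto-revert", "preventable": True},
    {"pattern": "vendor-outage", "preventable": False},
])
print(ranked[0]["id"], gaps)  # disk-filling {'auto-revert': 2}
```

The top of the ranked list is the natural candidate for **Start here**.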

## Drift check (required section)

The ground moves between incidents; this is where the kit notices. Each
week, flag:

- any `STACK.md` binding that failed or returned 403 during the week's work
- any reference file whose first-checks cite a tool or query that no
  longer responds
- anything in the `deploys` feed or announcement channels suggesting the
  infrastructure changed under the playbooks — a migration completed, a
  tool replaced, a service renamed
- the routine registry vs. reality: does the "Standing work" canvas match
  the channel's actual routines? Fix the registry; flag any routine that
  exists but was never registered
- open incidents with no update in >{{72h}} (the zombie list), each with
  its three-leg staleness evidence per the lifecycle section of `ONCALL.md`,
  framed as "close it or update it", never closed by Claude (rule 2)
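
The last two checks are mechanical enough to sketch. The helper names, field
names, and routine names are assumptions; the sketch only finds candidates by
last-update age and does not model the three-leg staleness evidence, which
`ONCALL.md` defines.

```python
from datetime import datetime, timedelta


def registry_drift(registered, actual):
    """Compare the "Standing work" canvas against the channel's routines."""
    return {
        "unregistered": sorted(set(actual) - set(registered)),
        "listed_but_missing": sorted(set(registered) - set(actual)),
    }


def zombie_candidates(incidents, now, threshold=timedelta(hours=72)):
    """List open incidents with no update past the threshold. Read-only."""
    return [
        i["id"] for i in incidents if i["open"] and now - i["last_update"] > threshold
    ]


# Made-up sample records.
drift = registry_drift(registered=["handoff", "digest"], actual=["handoff", "triage"])
stale = zombie_candidates(
    [
        {"id": "inc-a", "open": True, "last_update": datetime(2026, 1, 5)},
        {"id": "inc-b", "open": True, "last_update": datetime(2026, 1, 11)},
        {"id": "inc-c", "open": False, "last_update": datetime(2026, 1, 1)},
    ],
    now=datetime(2026, 1, 12),
)
print(stale)  # ['inc-a']
```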

Each flag arrives as a proposal, never an edit (rule 9): "re-run Discover
for this binding," a reference-file amendment PR, or "re-run the replay
against post-change incidents" (see the re-validation triggers in
`eval/replay.md`). A quiet week with no drift gets one line: "no drift
detected."
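
A sketch of rendering the section so that every flag carries a proposal. The
flag kinds and the pairing of each kind with a proposal are assumptions; pick
whichever proposal fits the actual drift.

```python
# Hypothetical flag kinds, each paired with an assumed default proposal.
PROPOSALS = {
    "binding_failed": "re-run Discover for this binding",
    "stale_first_check": "reference-file amendment PR",
    "infra_changed": "re-run the replay against post-change incidents",
    "zombie": "close it or update it",
}


def render_drift(flags):
    """Turn (kind, subject) pairs into text; changes nothing anywhere."""
    if not flags:
        return "no drift detected."
    return "\n".join(f"- {subject}: {PROPOSALS[kind]}" for kind, subject in flags)


print(render_drift([("binding_failed", "metrics")]))
# - metrics: re-run Discover for this binding
```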

## Discipline

- "Here's what happened" without "start here" is a diary, not a handoff —
  the priorities are the point.
- Never soften a preventable repeat. Write it plainly: "2 auto-reverts,
  both preventable."
- If the week was quiet, say so in two lines and stop. Padding a quiet week
  erodes trust in loud ones.
